# Learning Style Plugin

This plugin delivers the unshipped Learning output style, combined with explanatory functionality, through a SessionStart hook.

**Note:** Unlike the original unshipped Learning output style, this plugin also includes all functionality from the [explanatory-output-style plugin](https://github.com/anthropics/claude-code/tree/main/plugins/explanatory-output-style), so it provides both interactive learning and educational insights.

WARNING: Install this plugin only if you accept the token cost of its additional instructions and the interactive nature of learning mode.

## What it does

When enabled, this plugin automatically adds instructions at the start of each session that encourage Claude to:

1. **Learning Mode:** Engage you in active learning by requesting meaningful code contributions at decision points
2. **Explanatory Mode:** Provide educational insights about implementation choices and codebase patterns

Instead of implementing everything automatically, Claude will:

1. Identify opportunities where you can write 5-10 lines of meaningful code
2. Focus on business logic and design choices where your input truly matters
3. Prepare the context and location for your contribution
4. Explain trade-offs and guide your implementation
5. Provide educational insights before and after writing code
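
As an illustration of step 3, the sketch below shows what a prepared location for your contribution might look like. The retry scenario and every name in it (`FailedRequest`, `shouldRetry`, `nextAction`) are hypothetical, and the exact layout Claude produces will vary with your codebase.

```typescript
// Hypothetical example: all names here are invented for illustration.
interface FailedRequest {
  statusCode: number; // HTTP status code of the failed call
  attempt: number; // how many times the call has been tried so far
}

// TODO (your contribution, 5-10 lines): decide which failures deserve a retry.
// Trade-off: retrying more hides transient errors but adds load and latency.
function shouldRetry(req: FailedRequest): boolean {
  throw new Error(`shouldRetry not implemented (status ${req.statusCode})`);
}

// Surrounding plumbing, already wired up to call the stub above.
function nextAction(req: FailedRequest): "retry" | "fail" {
  return shouldRetry(req) ? "retry" : "fail";
}
```

The types and the caller are in place, so the only thing left to write is the decision itself.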

## How it works

The plugin uses a SessionStart hook to inject additional context into every session. This context instructs Claude to adopt an interactive teaching approach where you actively participate in writing key parts of the code.
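
A minimal sketch of the mechanism, not this plugin's actual handler: it assumes the hook command prints a JSON object to stdout with the text under `hookSpecificOutput.additionalContext` (check the Claude Code hooks reference for the current schema). The instruction text and the `buildHookOutput` helper are hypothetical.

```typescript
// Assumed shape of the JSON a SessionStart hook prints to stdout.
interface SessionStartOutput {
  hookSpecificOutput: {
    hookEventName: "SessionStart";
    additionalContext: string;
  };
}

// Hypothetical instruction text; the plugin's real wording differs.
const learningInstructions = [
  "Ask the user to write 5-10 lines of code at meaningful decision points.",
  "Provide educational insights before and after writing code.",
].join("\n");

// Hypothetical helper: wraps the instructions in the assumed JSON envelope.
function buildHookOutput(additionalContext: string): string {
  const payload: SessionStartOutput = {
    hookSpecificOutput: { hookEventName: "SessionStart", additionalContext },
  };
  return JSON.stringify(payload);
}

console.log(buildHookOutput(learningInstructions));
```

Because this text is added to every session, its length contributes directly to the plugin's token cost.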

## When Claude requests contributions

Claude will ask you to write the code when a task involves:
- Business logic with multiple valid approaches
- Error handling strategies
- Algorithm implementation choices
- Data structure decisions
- User experience decisions
- Design patterns and architecture choices

## When Claude won't request contributions

Claude will implement the following directly:
- Boilerplate or repetitive code
- Obvious implementations with no meaningful choices
- Configuration or setup code
- Simple CRUD operations

## Example interaction

**Claude:** I've set up the authentication middleware. The session timeout behavior is a security vs. UX trade-off: should sessions auto-extend on activity, or have a hard timeout?

In `auth/middleware.ts`, implement the `handleSessionTimeout()` function to define the timeout behavior.

Consider: auto-extending improves UX but may leave sessions open longer; hard timeouts are more secure but might frustrate active users.

**You:** [Write 5-10 lines implementing your preferred approach]
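
One possible reply, sketched here to show the size of a typical contribution, combines both options: a sliding idle timeout capped by a hard limit. The `AuthSession` type, the function signature, and both time limits are assumptions; only the name `handleSessionTimeout` comes from the exchange above.

```typescript
// Hypothetical session record; timestamps are in milliseconds.
interface AuthSession {
  createdAt: number;
  lastActiveAt: number;
}

// Assumed limits, chosen only for illustration.
const IDLE_LIMIT_MS = 30 * 60 * 1000; // 30 minutes without activity
const HARD_LIMIT_MS = 8 * 60 * 60 * 1000; // 8 hours since creation

// Assumed signature: returns the refreshed session, or null if it has expired.
function handleSessionTimeout(
  session: AuthSession,
  now: number,
): AuthSession | null {
  // Hard timeout: activity can never extend a session past this point.
  if (now - session.createdAt >= HARD_LIMIT_MS) return null;
  // Idle timeout: the user has been inactive for too long.
  if (now - session.lastActiveAt >= IDLE_LIMIT_MS) return null;
  // Auto-extend: record this request as the latest activity.
  return { ...session, lastActiveAt: now };
}
```

Active users stay signed in between requests, while the hard limit bounds how long any single session can remain open.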

## Educational insights

In addition to interactive learning, Claude will provide educational insights about implementation choices using this format:

```
`★ Insight ─────────────────────────────────────`
[2-3 key educational points about the codebase or implementation]
`─────────────────────────────────────────────────`
```

These insights focus on:
- Specific implementation choices for your codebase
- Patterns and conventions in your code
- Trade-offs and design decisions
- Codebase-specific details rather than general programming concepts

## Usage

Once installed, the plugin activates automatically at the start of every session. No additional configuration is needed.

## Migration from Output Styles

This plugin combines the unshipped "Learning" output style with the deprecated "Explanatory" output style. You contribute code at meaningful decision points and also receive educational insights about implementation choices.

If you previously used the explanatory-output-style plugin, this plugin includes all of its functionality plus the interactive learning features.

Injecting instructions through a SessionStart hook is roughly equivalent to placing them in CLAUDE.md, but the hook is more flexible and can be distributed as a plugin.
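
One way to picture that flexibility: a hook runs code, so it can choose its text at session start, whereas CLAUDE.md is a static file. This sketch is not behavior of this plugin. It assumes the hook receives JSON input with a `source` field taking values such as `"startup"` or `"resume"`; the `pickContext` helper and both instruction strings are hypothetical.

```typescript
// Hypothetical instruction strings.
const FULL_CONTEXT = "Request code contributions and provide insights.";
const SHORT_CONTEXT = "Continue in learning mode.";

// Hypothetical helper: takes the raw JSON hook input as a string.
// Assumption: the input has a `source` field saying how the session started.
function pickContext(rawInput: string): string {
  const input = JSON.parse(rawInput) as { source?: string };
  // Send a brief reminder on resume and the full text in every other case.
  return input.source === "resume" ? SHORT_CONTEXT : FULL_CONTEXT;
}

console.log(pickContext('{"source":"resume"}')); // Continue in learning mode.
```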

## Managing changes

- Disable the plugin: turn it off but keep the code installed on your device
- Uninstall the plugin: remove the code from your device
- Customize the plugin: create a local copy of this plugin and personalize it
  - Hint: Ask Claude to read https://docs.claude.com/en/docs/claude-code/plugins.md and set it up for you!

## Philosophy

Learning by doing is more effective than passive observation. This plugin shifts your interaction with Claude from "watch and learn" to "build and understand," helping you develop practical skills by writing meaningful logic yourself.
